# Small Business — Your AI Business Assistant

**By Anthropic**

One plugin that gives Claude everything it needs to help run your small
business: 44 skills spanning finance, sales, marketing, operations, and
hiring, including a router that understands plain English.

You don't need to memorize anything. Just tell Claude what you need ("I'm
stressed about making payroll," "a customer is angry," "who owes me money?")
and it picks the right skill and walks you through it. Every skill pauses
before taking action: nothing is sent, posted, or paid without your say-so.

> **Important**: This plugin assists with small business workflows but does not
> provide financial, tax, legal, or HR advice. All outputs should be reviewed by
> you (and, where appropriate, a qualified professional) before use.

---

## Getting started

1. Install the plugin. In Cowork, install it from
   [claude.com/plugins](https://claude.com/plugins/). In Claude Code:

   ```bash
   claude plugin marketplace add anthropics/knowledge-work-plugins
   claude plugin install small-business@knowledge-work-plugins
   ```
2. Say **"get me started"**. A 15-minute setup connects your first two
   tools, shows what the plugin can do with one real run, learns your
   business, and captures your brand so every report comes out in your colors.
3. From then on, just describe what you need.

No tools connected yet? Every skill still works from a CSV export, a
pasted email, an uploaded PDF, or plain conversation. Connectors make the
results deeper, but they are never mandatory.

Already connected a tool before installing? You may see it listed twice:
once under your own connectors and once on this plugin's Connectors tab.
It is the same tool. Either entry works, the plugin uses whichever is
authorized, and you never need to connect both.
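
The "whichever is authorized" rule can be sketched in a few lines of shell.
This is a minimal illustration only: the `pick_connector` function and the
`name:status` format are hypothetical and are not part of the plugin.

```bash
# Hypothetical sketch: pick_connector and the "name:status" format are
# assumptions for illustration, not the plugin's real interface.

# Print the name of the first authorized entry; return 1 if there is none.
pick_connector() {
  local entry
  for entry in "$@"; do
    # ${entry##*:} is the status, ${entry%:*} is the name.
    if [ "${entry##*:}" = "authorized" ]; then
      echo "${entry%:*}"
      return 0
    fi
  done
  return 1
}

pick_connector "personal:authorized" "plugin:not-connected"  # prints "personal"
pick_connector "personal:not-connected" "plugin:authorized"  # prints "plugin"
```

One authorized entry is enough in both calls, so connecting the second adds
nothing.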

---

## What you can say

**Money & cash**
- "Can I make payroll?" · "Cash forecast" · "Close the books"
- "Pay the bills" · "Who owes me money?" · "Taxes" / "1099s"
- "Build me a report" · "My recurring reports, on schedule"

**Sales & growth**
- "Find me customers" · "Who should I call?" · "Call list"
- "Write this outreach" · "Fill my funnel" · "Win back quiet customers"
- "Quote this job" / "proposal" / "RFP" · "Update the CRM"

**Marketing**
- "Is my marketing working?" · "Weekly growth brief"
- "Make the content" · "Run this brief" · "My ads" · "SEO"
- "What should I promote?"

**Customers & reputation**
- "What are customers saying?" · "A customer is upset"
- "Check my orders — anything about to blow up?"

**Operations & people**
- "Go through my email" · "Brief me" · "Monday brief"
- "Reorder" / "stock" · "Write a job post" · "Screen these applications"
- "Review this contract" · "Grants" / "government bids"

**Make it yours**
- "Update my brand" — your colors and logo on every page, from one link
- "Automate this" — turn a task you repeat into a named skill
- "Connect to my ERP" — connect a tool that has no official connector

---

## The 44 skills

**Finance (12):** ap-processor · cash-flow-snapshot · close-month ·
invoice-chase · month-end-prep · pay-the-bills · payroll-prep · plan-payroll ·
report-builder · report-pack · tax-prep · tax-season-organizer

**Sales & leads (8):** call-list · crm-autopilot · grow-pipeline ·
lead-finder · lead-triage · outreach-composer · reactivate · speed-to-lead

**Marketing (8):** ad-manager · canva-creator · content-strategy ·
growth-pulse · marketing-monday · review-reputation · seo-ai-visibility ·
social-content-engine

**Customers & proposals (4):** contract-review · grant-rfp-writer ·
proposal-builder · ticket-deflector

**Operations & hiring (5):** hiring-screener · inbox-manager ·
inventory-planner · job-post-builder · restock

**Briefings (2):** business-pulse · monday-brief

**Setup & building (5):** smb-onboard · smb-router · brand-style ·
build-agent · build-connector

Eleven of these skills (such as close-month and plan-payroll) are workflows
that chain other skills together, with an approval checkpoint at every step.
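
A minimal sketch of that chain-with-checkpoints pattern. The `run_workflow`
function and the step names are hypothetical; they show the shape of the idea,
not how the plugin is built.

```bash
# Hypothetical sketch: run_workflow and the step names are
# for illustration, not the plugin's real workflows.

# Ask for approval before each step; stop at the first answer that is not "yes".
run_workflow() {
  local step answer
  for step in "$@"; do
    echo "Ready to run $step. Approve? (yes/no)" >&2
    read -r answer || answer=""   # no answer counts as "no"
    if [ "$answer" != "yes" ]; then
      echo "Stopped before $step."
      return 1
    fi
    echo "Ran $step."             # a real workflow would invoke the skill here
  done
}

# Approve the first step and decline the second, so the third is never offered.
printf 'yes\nno\n' | run_workflow step-one step-two step-three || true
```

Because each step asks separately, approving one step never approves the
steps after it.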

---

## How it keeps you safe

- **Approval gates everywhere.** Nothing is sent, posted, paid, or written
  to your systems without an explicit yes. Coding bills (assigning them to
  accounts) and paying them are two separate approvals. Payroll is staged;
  you press the button.
- **No invented numbers.** A figure that can't be read is reported as
  unreadable, never guessed.
- **Your data stays yours.** Skills read what they need for the run and
  write only what you approve.
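
The first rule can be sketched as follows. The `gated` function is
hypothetical and only illustrates the rule.

```bash
# Hypothetical sketch: gated is for
# illustration, not a function the plugin provides.

# Approval gate: an action ($1) goes ahead only on an explicit "yes" ($2).
gated() {
  if [ "$2" = "yes" ]; then
    echo "done: $1"
  else
    echo "held: $1"
  fi
}

gated "code bill" "yes"    # prints "done: code bill"
gated "pay bill" ""        # prints "held: pay bill"
```

Coding and paying go through separate `gated` calls, so a yes to one is never
a yes to the other.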

---

**Current version:** 1.35.4 — 2026-12-16
